# Managed-agent templates for financial services

Every agent in this repo ships **two ways**: as a Cowork plugin your analysts can install today (see the vertical directories at the repo root), and as a Claude Managed Agent (CMA) template your platform team deploys behind your own workflow engine. **Same agent, same skills: pick your surface.** Each directory below holds a deploy manifest that references the canonical system prompt and skills from the matching plugin, so there is one source of truth.

From this directory, run `../scripts/deploy-managed-agent.sh <slug>` (where `<slug>` is the agent's directory name) to upload skills, create leaf workers, and `POST /v1/agents` with the resolved config. Each template ships with its own `steering-examples.json` (for example, [the `pitch-agent` one](./pitch-agent/steering-examples.json)) and a per-agent README covering its security tier and handoffs.

| Agent | Vertical plugin | Cowork tile | CMA steering event | Leaf workers |
|---|---|---|---|---|
| [`pitch-agent`](./pitch-agent/) | investment-banking | Comps, precedents, LBO → branded pitch deck | `Build pitch book: <target> / <acquirer>, thesis: <text>` | researcher · modeler · **deck-writer** |
| [`market-researcher`](./market-researcher/) | equity-research | Sector or theme → overview, landscape, peer comps, ideas shortlist | `Primer: <sector or theme>, angle: <text>` | sector-reader · comps-spreader · **note-writer** |
| [`earnings-reviewer`](./earnings-reviewer/) | equity-research | Earnings call + filings → model update → note draft | `Process earnings: <ticker> <period>` | transcript-reader · model-updater · **note-writer** |
| [`meeting-prep-agent`](./meeting-prep-agent/) | wealth-management | Briefing pack before every client meeting | `Briefing pack for <client-id>, meeting <event-id>` | profiler · news-reader · **pack-writer** |
| [`model-builder`](./model-builder/) | financial-analysis | DCF, LBO, 3-statement, comps — as a file | `Build <dcf\|lbo\|3-stmt> for <ticker>, assumptions: {...}` | data-puller · **builder** · auditor |
| [`gl-reconciler`](./gl-reconciler/) | financial-analysis | Finds breaks, traces root cause, routes for sign-off | `Reconcile GL vs subledger, trade date <D>, classes: <list>` | reader · critic · **resolver** |
| [`kyc-screener`](./kyc-screener/) | financial-analysis | Parses onboarding docs, runs rules, flags gaps | `Screen onboarding packet <id>` | doc-reader · rules-engine · **escalator** |
| [`valuation-reviewer`](./valuation-reviewer/) | private-equity | Ingests GP packages, runs valuation, stages LP reporting | `Review portco valuations for fund <X> as of <date>` | package-reader · valuation-runner · **publisher** |
| [`month-end-closer`](./month-end-closer/) | financial-analysis | Accruals, roll-forwards, variance commentary | `Close <entity> for period <YYYY-MM>` | ledger-reader · rollforward · **poster** |
| [`statement-auditor`](./statement-auditor/) | private-equity | Audits LP statements before distribution | `Tie out statement batch <id> against <fund> NAV pack` | statement-reader · reconciler · **flagger** |

The **bold** leaf worker in each row is the only worker in that template with `Write`.
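
A minimal sketch of how your workflow engine might fill in the steering-event templates from the table, refusing to send one with an unfilled `<placeholder>`. The template strings come from the table; `render_steering_event` and the sample values are hypothetical, and sending the event to a session is left out.

```python
import re

# Templates copied from the "CMA steering event" column.
TEMPLATES = {
    "earnings-reviewer": "Process earnings: <ticker> <period>",
    "kyc-screener": "Screen onboarding packet <id>",
    "month-end-closer": "Close <entity> for period <YYYY-MM>",
}

PLACEHOLDER = re.compile(r"<([^<>]+)>")


def render_steering_event(slug: str, values: dict[str, str]) -> str:
    """Hypothetical helper: substitute every <placeholder> in the agent's template."""
    template = TEMPLATES[slug]
    missing = [name for name in PLACEHOLDER.findall(template) if name not in values]
    if missing:
        raise ValueError(f"{slug}: missing values for {missing}")
    return PLACEHOLDER.sub(lambda match: values[match.group(1)], template)


# "ACME-US" and "2025-03" are made-up sample values.
event = render_steering_event("month-end-closer", {"entity": "ACME-US", "YYYY-MM": "2025-03"})
print(event)  # Close ACME-US for period 2025-03
```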

## Manifest vs API

The `agent.yaml` files use the real `POST /v1/agents` field names, plus a few shorthand conventions that the deploy script resolves before sending the request:

| Manifest convention | Resolves to |
|---|---|
| `system: {file: ../../plugins/agent-plugins/<slug>/agents/<slug>.md, append: "..."}` | `system: "<inlined contents + append>"` |
| `system: {text: "..."}` | `system: "<text>"` |
| `skills: [{from_plugin: ../../plugins/agent-plugins/<slug>}]` | uploads every `skills/*` under that dir → `[{type: custom, skill_id: ...}, ...]` |
| `skills: [{path: ../../...}]` | `skills: [{type: custom, skill_id: <uploaded-id>}]` |
| `callable_agents: [{manifest: ./subagents/x.yaml}]` | `callable_agents: [{type: agent, id: <created-id>, version: latest}]` |
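
These rules can be sketched as one pass over an already-parsed manifest. This is an illustration of the table, not the deploy script's code: `resolve`, `upload_skill`, and `create_agent` are hypothetical stand-ins, and `base` is the directory that the manifest's relative paths start from.

```python
from pathlib import Path
from typing import Callable


def resolve(
    manifest: dict,
    base: Path,
    upload_skill: Callable[[Path], str],  # hypothetical: returns the uploaded skill id
    create_agent: Callable[[Path], str],  # hypothetical: returns the created agent id
) -> dict:
    """Turn manifest shorthands into plain API fields; other keys pass through."""
    body = dict(manifest)

    system = manifest.get("system")
    if isinstance(system, dict):
        if "file" in system:
            # From the table: inlined contents + append.
            prompt = (base / system["file"]).read_text(encoding="utf-8")
            body["system"] = prompt + system.get("append", "")
        else:
            body["system"] = system["text"]

    if "skills" in manifest:
        skill_dirs: list[Path] = []
        for entry in manifest["skills"]:
            if "from_plugin" in entry:
                # From the table: every skills/* under the plugin dir is uploaded.
                root = base / entry["from_plugin"] / "skills"
                skill_dirs += sorted(root.glob("*"))
            else:
                skill_dirs.append(base / entry["path"])
        body["skills"] = [{"type": "custom", "skill_id": upload_skill(d)} for d in skill_dirs]

    if "callable_agents" in manifest:
        body["callable_agents"] = [
            {"type": "agent", "id": create_agent(base / e["manifest"]), "version": "latest"}
            for e in manifest["callable_agents"]
        ]
    return body


# Made-up manifest, with stub callbacks that derive fake ids from the paths.
body = resolve(
    {
        "system": {"text": "You are a demo agent."},
        "skills": [{"path": "skills/demo"}],
        "callable_agents": [{"manifest": "./subagents/x.yaml"}],
    },
    Path("."),
    upload_skill=lambda path: f"skill-{path.name}",
    create_agent=lambda path: f"agent-{path.stem}",
)
print(body["callable_agents"])  # [{'type': 'agent', 'id': 'agent-x', 'version': 'latest'}]
```

The resolved body needs skill and worker ids, which is why skills are uploaded and leaf workers are created before the orchestrator's own `POST /v1/agents`.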

> **Research preview:** `callable_agents` (multi-agent delegation) supports **one delegation level**. An orchestrator can call workers; workers cannot call further subagents.
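
One way to catch a violation before deploying is to check that no worker manifest declares `callable_agents` of its own. A minimal sketch, assuming the manifests are already parsed into dicts keyed by their path; `nested_delegators` and the file names are hypothetical.

```python
def nested_delegators(orchestrator: dict, workers: dict[str, dict]) -> list[str]:
    """Hypothetical lint: list worker manifests that would add a second delegation level."""
    refs = [entry["manifest"] for entry in orchestrator.get("callable_agents", [])]
    return [ref for ref in refs if workers[ref].get("callable_agents")]


# Made-up manifests: a.yaml is a proper leaf, b.yaml tries to delegate further.
orchestrator = {
    "callable_agents": [{"manifest": "./subagents/a.yaml"}, {"manifest": "./subagents/b.yaml"}]
}
workers = {
    "./subagents/a.yaml": {},
    "./subagents/b.yaml": {"callable_agents": [{"manifest": "./c.yaml"}]},
}
print(nested_delegators(orchestrator, workers))  # ['./subagents/b.yaml']
```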

## Cross-agent handoffs

The named agents in the table above never call each other directly. When one agent needs another, it emits a `handoff_request` in its output; [`../scripts/orchestrate.py`](../scripts/orchestrate.py) (or your own Temporal, Airflow, or Guidewire event bus) routes the request to the target session as a new steering event. The reference script accepts only targets on a hard allowlist and validates each payload against a schema; see its header comment for the threat model.
